# Connectors

## How tool references work

Plugin files use `~~category` as a placeholder for whatever tool the user connects in that category. For example, `~~chat` might mean Slack, Microsoft Teams, or any other chat tool with an MCP server.

Plugins are **tool-agnostic**: they describe workflows in terms of categories (chat, email, cloud storage, etc.) rather than specific products. The `.mcp.json` file pre-configures specific MCP servers, but any MCP server in the same category works.
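
As a rough sketch, moving to a different chat tool could come down to swapping one server entry in `.mcp.json`. The `mcpServers` key, the `type` and `url` fields, the server names, the example.com URLs, and the `swap_server` helper are all assumptions; check the plugin's actual `.mcp.json` for the real layout.

```python
import json

# Assumed .mcp.json layout; the server name and URL are placeholders.
config_text = """
{
  "mcpServers": {
    "slack": {"type": "http", "url": "https://example.com/slack/mcp"}
  }
}
"""


def swap_server(text: str, old: str, new: str, entry: dict) -> str:
    """Hypothetical helper: replace one MCP server entry with another."""
    config = json.loads(text)
    servers = config["mcpServers"]
    servers.pop(old, None)  # Ignore the case where the old server is absent.
    servers[new] = entry
    return json.dumps(config, indent=2)


# Swap the chat server; workflows that refer to ~~chat need no edits.
updated = swap_server(
    config_text,
    "slack",
    "teams",
    {"type": "http", "url": "https://example.com/teams/mcp"},
)
print(list(json.loads(updated)["mcpServers"]))
# ['teams']
```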

This plugin uses `~~category` references extensively as source labels in search output (e.g. `~~chat:`, `~~email:`). These labels are intentional: each one is a dynamic category marker that resolves to whichever tool is connected in that category.
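
A small sketch of how such labels might resolve to the connected tool, with each result tagged by its category. The `Hit` type, the `CONNECTED_TOOL` table, the `render` helper, and the sample titles are hypothetical.

```python
from typing import NamedTuple


class Hit(NamedTuple):
    """Hypothetical search result."""
    category: str
    title: str


# Hypothetical lookup from a category placeholder to the tool connected for it.
CONNECTED_TOOL = {
    "~~chat": "Slack",
    "~~email": "Microsoft 365",
}


def render(hits: list) -> str:
    """Prefix each result with the tool its category label resolves to."""
    return "\n".join(
        f"{CONNECTED_TOOL[hit.category]}: {hit.title}" for hit in hits
    )


print(render([
    Hit("~~chat", "Launch date thread"),
    Hit("~~email", "Budget follow-up"),
]))
# Slack: Launch date thread
# Microsoft 365: Budget follow-up
```

If Microsoft Teams were connected for chat instead of Slack, the same `~~chat:` label would resolve to Microsoft Teams, so the plugin files do not depend on the product.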

## Connectors for this plugin

| Category | Placeholder | Included servers | Other options |
|----------|-------------|-----------------|---------------|
| Chat | `~~chat` | Slack | Microsoft Teams, Discord |
| Email | `~~email` | Microsoft 365 | — |
| Cloud storage | `~~cloud storage` | Microsoft 365 | Dropbox |
| Knowledge base | `~~knowledge base` | Notion, Guru | Confluence, Slite |
| Project tracker | `~~project tracker` | Atlassian (Jira/Confluence), Asana | Linear, monday.com |
| CRM | `~~CRM` | *(not pre-configured)* | Salesforce, HubSpot |
| Office suite | `~~office suite` | Microsoft 365 | Google Workspace |
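
The table can be read as a lookup from placeholder to candidate servers. A minimal sketch, assuming servers are identified by the product names listed above, that reports which placeholders have no connected server. The `CONNECTORS` table and the `unresolved` helper are hypothetical, and the check only knows the listed products even though other MCP servers in a category also work.

```python
# Hypothetical encoding of the table: placeholder -> (included, other options).
CONNECTORS = {
    "~~chat": ({"Slack"}, {"Microsoft Teams", "Discord"}),
    "~~email": ({"Microsoft 365"}, set()),
    "~~cloud storage": ({"Microsoft 365"}, {"Dropbox"}),
    "~~knowledge base": ({"Notion", "Guru"}, {"Confluence", "Slite"}),
    "~~project tracker": ({"Atlassian", "Asana"}, {"Linear", "monday.com"}),
    "~~CRM": (set(), {"Salesforce", "HubSpot"}),
    "~~office suite": ({"Microsoft 365"}, {"Google Workspace"}),
}


def unresolved(connected: set) -> list:
    """Hypothetical helper: list placeholders with no listed server connected."""
    return [
        placeholder
        for placeholder, (included, other) in CONNECTORS.items()
        if not (included | other) & connected
    ]


# Every server from the "Included servers" column.
defaults = set().union(*(included for included, _ in CONNECTORS.values()))

print(unresolved(defaults))                # ['~~CRM']
print(unresolved(defaults | {"HubSpot"}))  # []
```

One server can cover several categories: Microsoft 365 is the included server for `~~email`, `~~cloud storage`, and `~~office suite`, so disconnecting it affects all three.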
