# Enterprise Search

An enterprise search plugin designed primarily for [Cowork](https://claude.com/product/cowork), Anthropic's agentic desktop application. It also works in Claude Code. Search your company's email, chat, documents, and wikis from one place, without switching between apps.

---

## How It Works

One query searches all your connected tools simultaneously. Claude decomposes your question, runs targeted searches across every source, and synthesizes the results into a single coherent answer with source attribution.

```
You: "What did we decide about the API redesign?"
              ↓ Claude searches
~~chat: #engineering thread from Tuesday with the decision
~~email: Follow-up email from Sarah with the spec
~~cloud storage: Updated API design doc (modified yesterday)
              ↓ Claude synthesizes
"The team decided on Tuesday to go with REST over GraphQL.
 Sarah sent the updated spec Thursday. The design doc
 reflects the final approach."
```

No tab switching. No remembering which tool has what. Ask the question, get the answer.
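
The fan-out-then-synthesize flow can be pictured as the minimal sketch below. It is not the plugin's implementation: `Hit`, `search_all`, `synthesize`, and the two fake sources are hypothetical, and plain string joining stands in for the synthesis Claude actually performs.

```python
import asyncio
from dataclasses import dataclass
from typing import Awaitable, Callable


@dataclass(frozen=True)
class Hit:
    """Hypothetical result shape: a snippet plus the source it came from."""
    source: str
    text: str


# Assumption: each connected source behaves like an async query -> snippets function.
SearchFn = Callable[[str], Awaitable[list[str]]]


async def search_all(query: str, sources: dict[str, SearchFn]) -> list[Hit]:
    """Query every source concurrently and tag each snippet with its origin."""
    names = list(sources)
    # gather() runs the searches concurrently and returns results in input order.
    batches = await asyncio.gather(*(sources[name](query) for name in names))
    return [Hit(name, text) for name, batch in zip(names, batches) for text in batch]


def synthesize(hits: list[Hit]) -> str:
    """Stand-in for synthesis: one attributed line per hit."""
    return "\n".join(f"{hit.text} [{hit.source}]" for hit in hits)


# Hypothetical sources that return canned snippets.
async def fake_chat(query: str) -> list[str]:
    return ["Team chose REST over GraphQL on Tuesday."]


async def fake_email(query: str) -> list[str]:
    return ["Sarah sent the updated spec Thursday."]


hits = asyncio.run(search_all("API redesign", {"chat": fake_chat, "email": fake_email}))
answer = synthesize(hits)
print(answer)
```

Because the searches run concurrently, total wait time tracks the slowest source rather than the sum of all of them.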

---

## What It Searches

> Placeholders such as `~~chat` stand for whichever tool you have connected in that category. See [CONNECTORS.md](CONNECTORS.md) for the placeholders and to check which tools are connected.

Connect any combination of sources. The more you connect, the more complete your answers.

| Source | What it finds |
|--------|---------------|
| **~~chat** | Messages, threads, channels, DMs |
| **~~email** | Emails, attachments, conversations |
| **~~cloud storage** | Docs, sheets, slides, PDFs |
| **Wiki / Knowledge Base** | Internal documentation, runbooks |
| **Project Management** | Tasks, issues, epics, milestones |
| **CRM** | Accounts, contacts, opportunities |
| **Ticketing** | Support tickets, customer issues |

Each source is a Model Context Protocol (MCP) connection. Add more sources in your MCP settings to expand what Claude can search.
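
As a rough illustration of what adding a source amounts to, this sketch builds one new server entry. It assumes a `.mcp.json`-style config with an `mcpServers` map and an HTTP server; the `add_mcp_source` helper, the `wiki` name, and the URL are hypothetical, so use the values your tool's MCP server documents.

```python
import json


def add_mcp_source(config: dict, name: str, url: str) -> dict:
    """Hypothetical helper: return a copy of config with one more MCP server."""
    # Assumption: servers live under "mcpServers" with "type" and "url" fields.
    servers = dict(config.get("mcpServers", {}))
    if name in servers:
        raise ValueError(f"source {name!r} is already configured")
    servers[name] = {"type": "http", "url": url}
    return {**config, "mcpServers": servers}


# Placeholder name and URL; substitute your own server's details.
config = add_mcp_source({}, "wiki", "https://wiki.example.com/mcp")
print(json.dumps(config, indent=2))
```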

---

## Commands

| Command | What it does |
|---------|--------------|
| `/search` | Search across all connected sources in one query |
| `/digest` | Generate a daily or weekly digest of activity across all sources |

### Search

```
/enterprise-search:search what's the status of Project Aurora?
/enterprise-search:search from:sarah about:budget after:2025-01-01
/enterprise-search:search decisions made in #product this week
```

Supported filters: `from:`, `in:`, `after:`, `before:`, `type:`. Claude translates each filter into the native query syntax of every source it searches.
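
One way to think about filter translation is sketched here. The function names are for illustration, and the chat dialect follows the filter mapping in the plugin's Search Strategy skill; the real syntax depends on the tools you connect.

```python
FILTERS = {"from", "in", "after", "before", "type"}

# Dialects: how each source spells the filters it understands.
DIALECTS = {
    "chat": {
        "from": lambda v: "from:" + v,
        "in": lambda v: "in:" + v,
        "after": lambda v: "after:" + v,
        "before": lambda v: "before:" + v,
        "type": lambda v: {"thread": "is:thread", "file": "has:file"}.get(v),
    },
}


def parse_query(raw: str) -> tuple[str, dict[str, str]]:
    """Split a query into free text and recognized key:value filters."""
    terms, filters = [], {}
    for token in raw.split():
        key, sep, value = token.partition(":")
        if sep and value and key in FILTERS:
            filters[key] = value
        else:
            terms.append(token)  # unrecognized tokens stay in the free text
    return " ".join(terms), filters


def translate(text: str, filters: dict[str, str], source: str) -> tuple[str, dict[str, str]]:
    """Return the native query plus any filters this source cannot express."""
    dialect = DIALECTS[source]
    parts = [text] if text else []
    leftover = {}
    for key, value in filters.items():
        native = dialect[key](value) if key in dialect else None
        if native:
            parts.append(native)
        else:
            leftover[key] = value
    return " ".join(parts), leftover


text, filters = parse_query("budget from:sarah after:2025-01-01 type:pdf")
print(translate(text, filters, "chat"))
# ('budget from:sarah after:2025-01-01', {'type': 'pdf'})
```

Returning the leftover filters, rather than dropping them, lets the caller apply them to the results afterward.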

### Digest

```
/enterprise-search:digest --daily      # What happened today across all sources
/enterprise-search:digest --weekly     # Weekly rollup grouped by project/topic
```

Highlights action items, decisions, and mentions of you. Groups activity by topic so you can skim what matters.
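
A minimal sketch of that grouping, assuming each item has already been labeled with a topic and a kind. The `Activity` shape, the rolling 1-day and 7-day windows, the priority order, and the sample items are all assumptions.

```python
from collections import defaultdict
from dataclasses import dataclass
from datetime import datetime, timedelta

# Assumption: rolling windows rather than calendar days or weeks.
WINDOWS = {"daily": timedelta(days=1), "weekly": timedelta(days=7)}
# Assumption: action items rank above decisions, which rank above mentions.
PRIORITY = {"action": 0, "decision": 1, "mention": 2}


@dataclass(frozen=True)
class Activity:
    """Hypothetical pre-labeled activity item."""
    topic: str
    kind: str
    text: str
    when: datetime


def build_digest(items: list[Activity], period: str, now: datetime) -> dict[str, list[Activity]]:
    """Keep items inside the window, group by topic, and put highlights first."""
    cutoff = now - WINDOWS[period]
    groups = defaultdict(list)
    for item in items:
        if item.when >= cutoff:
            groups[item.topic].append(item)
    for entries in groups.values():
        # Unlabeled kinds sort last; ties go to the most recent item.
        entries.sort(key=lambda a: (PRIORITY.get(a.kind, len(PRIORITY)), now - a.when))
    return dict(groups)


now = datetime(2025, 3, 7, 9, 0)
items = [  # made-up sample activity
    Activity("Aurora", "mention", "Alex tagged you", datetime(2025, 3, 6, 15, 0)),
    Activity("Aurora", "action", "Review the spec", datetime(2025, 3, 4, 10, 0)),
    Activity("Database", "decision", "Switch to Postgres", datetime(2025, 3, 3, 11, 0)),
]
for topic, entries in build_digest(items, "weekly", now).items():
    print(topic, [entry.text for entry in entries])
```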

---

## Skills

Three skills power the search experience:

**Search Strategy**: Breaks your natural-language question into targeted searches, translates them for each source, handles ambiguity, and falls back to the remaining sources when one is unavailable.
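
A toy version of this planning step might look like the following. Stopword removal and a capitalization heuristic are simple swapped-in techniques, not how Claude reads your question; `plan_searches` and the per-source query shapes are hypothetical.

```python
import re

# Assumption: a tiny stopword list, just enough for the example.
STOPWORDS = {"when", "did", "we", "to", "what", "who", "the", "about", "our"}


def plan_searches(question: str, available: set[str]) -> tuple[dict[str, str], list[str]]:
    """Build one query per available source and report the sources skipped."""
    words = re.findall(r"[A-Za-z0-9]+", question)
    terms = [w.lower() for w in words if w.lower() not in STOPWORDS]
    # Treat capitalized words after the first as entities; if there are none,
    # the question is ambiguous, so widen the search to every term.
    entities = [w.lower() for w in words[1:] if w[0].isupper()] or terms
    queries = {  # hypothetical query shape per source
        "chat": " ".join(terms),
        "email": " ".join(f"subject:{e}" for e in entities),
        "cloud storage": " ".join(entities),
    }
    plan = {source: q for source, q in queries.items() if source in available}
    skipped = sorted(set(queries) - available)
    return plan, skipped


plan, skipped = plan_searches("when did we decide to switch to Postgres?", {"chat", "email"})
print(plan)     # {'chat': 'decide switch postgres', 'email': 'subject:postgres'}
print(skipped)  # ['cloud storage']
```

Reporting skipped sources lets the final answer say where it did not look.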

**Source Management**: Tracks which MCP sources are available, guides you through connecting new ones, manages source priority, and handles rate limits.
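
Priority ordering and rate-limit handling could be combined as in this sketch, which assumes exponential backoff as the retry policy. The `RateLimited` exception, retry count, delays, and priority numbers are hypothetical.

```python
import time
from typing import Callable


class RateLimited(Exception):
    """Hypothetical signal that a source is throttling requests."""


def call_with_backoff(fn: Callable[[], list[str]], sleep=time.sleep,
                      retries: int = 3, base_delay: float = 0.5) -> list[str]:
    """Retry a throttled call, doubling the wait after each failure."""
    attempt = 0
    while True:
        try:
            return fn()
        except RateLimited:
            if attempt == retries:
                raise  # out of retries; let the caller decide
            sleep(base_delay * 2 ** attempt)
            attempt += 1


def query_by_priority(sources: dict, sleep=time.sleep) -> tuple[dict, list[str]]:
    """Query sources in priority order (lowest number first, an assumption)."""
    results, throttled = {}, []
    for name, (_, fn) in sorted(sources.items(), key=lambda item: item[1][0]):
        try:
            results[name] = call_with_backoff(fn, sleep)
        except RateLimited:
            throttled.append(name)  # keep going with the other sources
    return results, throttled


def always_throttled() -> list[str]:
    raise RateLimited


delays: list[float] = []  # record waits instead of actually sleeping
results, throttled = query_by_priority(
    {"wiki": (2, always_throttled), "chat": (1, lambda: ["decision thread"])},
    sleep=delays.append,
)
print(results, throttled, delays)
# {'chat': ['decision thread']} ['wiki'] [0.5, 1.0, 2.0]
```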

**Knowledge Synthesis**: Combines results from multiple sources into coherent answers. Removes information duplicated across sources, attributes each result to its source, scores confidence by freshness and authority, and summarizes large result sets.
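
To make deduplication and confidence scoring concrete, here is a sketch that assumes word-level Jaccard similarity for duplicates and an authority weight times an exponential freshness decay for confidence. The weights, 30-day half-life, 0.8 threshold, and sample results are illustrative assumptions.

```python
import re
from dataclasses import dataclass

# Hypothetical authority weights and freshness half-life.
AUTHORITY = {"wiki": 1.0, "cloud storage": 0.9, "email": 0.7, "chat": 0.6}
HALF_LIFE_DAYS = 30


@dataclass(frozen=True)
class Result:
    source: str
    text: str
    age_days: float


def confidence(result: Result) -> float:
    """Authority weight, halved for every HALF_LIFE_DAYS of age."""
    return AUTHORITY.get(result.source, 0.5) * 0.5 ** (result.age_days / HALF_LIFE_DAYS)


def jaccard(a: str, b: str) -> float:
    """Shared words divided by total distinct words."""
    x, y = (set(re.findall(r"\w+", s.lower())) for s in (a, b))
    return len(x & y) / len(x | y) if x | y else 1.0


def merge(results: list[Result], threshold: float = 0.8) -> list[tuple[Result, list[str]]]:
    """Keep the most confident copy of each duplicate and credit every source."""
    merged: list[tuple[Result, list[str]]] = []
    for result in sorted(results, key=confidence, reverse=True):
        for best, sources in merged:
            if jaccard(best.text, result.text) >= threshold:
                sources.append(result.source)
                break
        else:  # no near-duplicate found, so start a new entry
            merged.append((result, [result.source]))
    return merged


merged = merge([  # made-up sample results
    Result("chat", "We are switching to Postgres", 2),
    Result("email", "We are switching to Postgres.", 1),
    Result("wiki", "Database backup runbook", 60),
])
for best, sources in merged:
    print(f"{confidence(best):.2f} {best.text} {sources}")
```

Multiplying the two factors means a stale page from an authoritative source can rank below a fresh message from a less formal one.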

---

## Example Workflows

### Finding a decision

```
You: /enterprise-search:search when did we decide to switch to Postgres?

Claude searches:
  ~~chat → #engineering, #infrastructure for "postgres" "switch" "decision"
  ~~email → threads with "postgres" in subject
  ~~cloud storage → docs mentioning database migration

Result: "The decision was made March 3 in #infrastructure (link).
         Sarah's email on March 4 confirmed the timeline.
         The migration plan doc was updated March 5."
```

### Catching up after time off

```
You: /enterprise-search:digest --weekly

Claude scans:
  ~~chat → channels you're in, DMs, mentions
  ~~email → inbox activity
  ~~cloud storage → docs shared with you or modified

Result: Grouped summary by project with action items
        flagged and decisions highlighted.
```

### Finding an expert

```
You: /enterprise-search:search who knows about our Kubernetes setup?

Claude searches:
  ~~chat → messages about Kubernetes, k8s, clusters
  ~~cloud storage → docs authored about infrastructure
  Wiki → runbooks and architecture docs

Result: "Based on message history and doc authorship,
         Alex and Priya are your go-to people for k8s.
         Here's the main runbook (link)."
```
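
Ranking people by message history and doc authorship could be approximated with a weighted count, as in this sketch. The 3-to-1 weighting of docs over messages, `rank_experts`, and the sample items are assumptions, not the plugin's scoring.

```python
import re
from collections import Counter

# Assumption: authoring a doc signals more expertise than sending a message.
WEIGHTS = {"doc": 3, "message": 1}


def rank_experts(items: list[tuple[str, str, str]], terms: set[str],
                 top: int = 2) -> list[tuple[str, int]]:
    """Score authors of (author, kind, text) items that mention any topic term."""
    scores: Counter[str] = Counter()
    for author, kind, text in items:
        if terms & set(re.findall(r"\w+", text.lower())):
            scores[author] += WEIGHTS[kind]
    return scores.most_common(top)


items = [  # made-up sample items
    ("Alex", "doc", "Kubernetes runbook"),
    ("Alex", "message", "k8s upgrade is done"),
    ("Priya", "message", "Draining the staging cluster"),
    ("Priya", "message", "New clusters are live"),
    ("Sarah", "message", "Budget review moved"),
]
experts = rank_experts(items, {"kubernetes", "k8s", "cluster", "clusters"})
print(experts)  # [('Alex', 4), ('Priya', 2)]
```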

---

## Getting Started

```bash
# 1. Install
claude plugin marketplace add anthropics/knowledge-work-plugins
claude plugin install enterprise-search@knowledge-work-plugins

# 2. Search across everything (type this in a Claude session, not in your shell)
/enterprise-search:search [your question here]

# 3. Get a digest (also in a Claude session)
/enterprise-search:digest --daily
```

Search results are only as complete as the sources you connect via MCP. Start with `~~chat`, `~~email`, and `~~cloud storage`, then add your wiki, project management tool, and CRM as needed.

---

## Philosophy

Knowledge workers spend hours every week hunting for information scattered across tools. The answer exists somewhere (a Slack thread, an email chain, a doc, a wiki page), but finding it means searching each tool individually, cross-referencing results, and hoping you checked the right place.

Enterprise Search treats all your tools as one searchable knowledge base. One query, all sources, synthesized results. Your company's knowledge shouldn't be locked in silos. Search everything at once.
